# shopping-agent/managed-agents

This directory deploys the shopping agent as an Anthropic-hosted agent on the
[Managed Agents API](https://platform.claude.com/docs/en/managed-agents/overview) (beta).
The platform runs the agent loop and holds the session; the skills, prompt, and tool
contracts come from this repo; your commerce data stays behind an MCP server you host. The
agent sees only what that server returns on each call.

```
your app  ──user.message──►  hosted agent (agent.yaml: model and effort, system.md, skills)
          ◄──agent.message, agent.custom_tool_use──┘        │ MCP over HTTPS, credential from a vault
                                                            ▼
                                   your infrastructure: storefront-mcp-server -> StorefrontBackend
```

| Path | Contents |
|---|---|
| `shopping-agent/agent.yaml` | The manifest: 5 skills, 13 storefront tools, 7 presentation tools |
| `shopping-agent/system.md` | The system prompt, derived from `shopping_agent.prompt.build_static_system`; its header lists what differs |
| [`storefront-mcp-server/`](storefront-mcp-server/) | The reference MCP server over a `StorefrontBackend`; the part you replace |
| `../../scripts/deploy_managed_agent.sh` | Resolves the manifest (`commerce_common.manifest`) and posts it; dry run by default |

## Quick start

```bash
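# Run from the repository root. Dry run: print the /v1/agents body without posting it.
scripts/deploy_managed_agent.sh shopping-agent/managed-agents/shopping-agent

# In a second terminal: start the reference MCP server and leave it running.
python shopping-agent/managed-agents/storefront-mcp-server/storefront_mcp_server.py
# Serves 127.0.0.1:8200/mcp; reach it through an HTTPS tunnel or your gateway (see its README).

# Live deploy. Replace the placeholders; the quotes keep < and > from acting as redirections.
export ANTHROPIC_API_KEY="<API_KEY>"
export STOREFRONT_MCP_URL="https://<YOUR_HOST>/mcp"
scripts/deploy_managed_agent.sh shopping-agent/managed-agents/shopping-agent --live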
```

The live deploy uploads the five skills, creates the agent, and prints the agent id. Sessions
need an environment and a vault holding the MCP server's credential; the platform matches
the vault entry to the manifest's server by URL.

```bash
# Headers shared by both requests, as a bash array.
H=(-H "content-type: application/json" -H "x-api-key: $ANTHROPIC_API_KEY"
   -H "anthropic-version: 2023-06-01" -H "anthropic-beta: managed-agents-2026-04-01")

# Create an environment with limited networking that allows your MCP host.
curl -sS https://api.anthropic.com/v1/environments "${H[@]}" -d '{"name": "commerce",
  "config": {"type": "cloud", "networking": {"type": "limited", "allow_mcp_servers": true,
             "allowed_hosts": ["<YOUR_HOST>"]}}}'

# Start a session from the agent, the environment above, and the vault with the credential.
curl -sS https://api.anthropic.com/v1/sessions "${H[@]}" -d '{"agent": "<AGENT_ID>",
  "environment_id": "<ENVIRONMENT_ID>", "vault_ids": ["<VAULT_ID>"]}'
```
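Your host now appears in three places (`STOREFRONT_MCP_URL`, the vault entry, and
`allowed_hosts`), so a small preflight can catch a mismatch before a session does. This is a
minimal sketch: `preflight` and the example hosts are hypothetical.

```python
from urllib.parse import urlsplit


def preflight(mcp_url: str, vault_url: str, allowed_hosts: list) -> list:
    """Hypothetical helper: list the mismatches between the three settings."""
    problems = []
    parts = urlsplit(mcp_url)
    if parts.scheme != "https":
        problems.append("MCP URL is not HTTPS")
    # The vault entry is matched to the manifest's server by URL.
    if vault_url != mcp_url:
        problems.append("vault entry URL differs from the manifest URL")
    if parts.hostname not in allowed_hosts:
        problems.append("host is missing from allowed_hosts")
    return problems


# Hypothetical hosts; the vault URL points at a different host.
print(preflight("https://shop.example.com/mcp", "https://old-shop.example.com/mcp",
                ["shop.example.com"]))
# ['vault entry URL differs from the manifest URL']
```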

Once the session exists, post `user.message` events to it and read its event stream.
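A minimal sketch of both halves, reusing the headers from the `curl` calls. The
`/sessions/<id>/events` path, the `events` and `content` body shape, and the stream being
server-sent events with one JSON `data:` line per event are assumptions to check against
the API reference; both helper names are hypothetical.

```python
import json
import urllib.request

API = "https://api.anthropic.com/v1"


def user_message_request(session_id: str, text: str, api_key: str) -> urllib.request.Request:
    """Hypothetical helper: build (but do not send) the POST for one user.message."""
    # Assumption: endpoint path and body shape.
    body = {"events": [{"type": "user.message", "content": [{"type": "text", "text": text}]}]}
    return urllib.request.Request(
        f"{API}/sessions/{session_id}/events",
        data=json.dumps(body).encode(),
        headers={
            "content-type": "application/json",
            "x-api-key": api_key,
            "anthropic-version": "2023-06-01",
            "anthropic-beta": "managed-agents-2026-04-01",
        },
        method="POST",
    )


def parse_events(lines):
    """Hypothetical helper: yield one dict per event from an iterable of byte lines."""
    for raw in lines:
        line = raw.decode().rstrip("\r\n")
        # Assumption: each event is a single JSON `data:` line; other lines are skipped.
        if line.startswith("data:"):
            yield json.loads(line[len("data:"):])
```

Send the request with `urllib.request.urlopen`; the response object for the stream iterates
over byte lines, so it can be passed straight to `parse_events`. Opening the stream before
posting is the safer order if the stream only carries events emitted after you connect.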

## What your application handles

- `agent.message`: assistant text; render it as chat.
- `agent.custom_tool_use`: a presentation tool call. Validate the payload against
  `shopping_agent/tools/presentation.py`, fill in titles, prices, and order data by id from
  your own systems (`shopping_agent/enrichment.py` is the reference join), render it, and
  reply with a `user.custom_tool_result`. Every call, `present_suggestions` included, needs
  a reply or the session waits. The assistant's text for the turn arrives as the
  `agent.message` that follows your result for the suggestion chips (`present_suggestions`).
- `session.status_idle` with `stop_reason: requires_action`: a write is waiting for
  confirmation; show your UI and reply with a `user.tool_confirmation`.
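These three cases can be sketched as one dispatcher that returns the events to post back.
The field names (`id`, `name`, `input`, `content`, `custom_tool_use_id`, `event_ids`,
`tool_use_id`, `result`) and the `allow` and `deny` values are the Managed Agents API's. The
catalog row and the `render`, `confirm` and `ids_of` callbacks are placeholders (`ids_of`
reads the ids out of a tool call's payload), and `enrich` is a hypothetical stand-in for the
validation and join.

```python
# Hypothetical stand-in for your own systems of record.
CATALOG = {"sku-1": {"title": "Example shoe", "price": "89.00"}}


def enrich(ids: list) -> list:
    """Hypothetical join: look display data up by id instead of trusting the payload."""
    unknown = [i for i in ids if i not in CATALOG]
    if unknown:
        raise ValueError(f"unknown product ids: {unknown}")
    return [{"id": i, **CATALOG[i]} for i in ids]


def handle(event: dict, render, confirm, ids_of, answered: set) -> list:
    """Return the reply events for one incoming event."""
    kind = event["type"]
    if kind == "agent.message":
        render("chat", event["content"])
        return []
    if kind == "agent.custom_tool_use":
        try:
            render(event["name"], enrich(ids_of(event["name"], event["input"])))
            text = "rendered"
        except ValueError as err:
            text = f"rejected: {err}"  # still reply, or the session waits
        answered.add(event["id"])
        return [{"type": "user.custom_tool_result", "custom_tool_use_id": event["id"],
                 "content": [{"type": "text", "text": text}]}]
    if kind == "session.status_idle" and event["stop_reason"]["type"] == "requires_action":
        # Skip calls already answered above; ask the shopper about the rest.
        waiting = [i for i in event["stop_reason"]["event_ids"] if i not in answered]
        return [{"type": "user.tool_confirmation", "tool_use_id": i,
                 "result": "allow" if confirm(i) else "deny"} for i in waiting]
    return []
```

A rejected payload still produces a `user.custom_tool_result`, so the session keeps moving
and the agent learns why nothing was shown. The `answered` set is a precaution in case the
idle event also lists presentation calls.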

## Tool permissions

The MCP toolset is deny-by-default: a tool the server adds is unusable until it is enabled
in the manifest. Reads run without confirmation; writes pause the session (`always_ask`),
and the server enforces its provenance checks and caps regardless of the manifest's policy.

- **Storefront tools** (from the `storefront` MCP server): `search_products`, `get_product_details`, `get_cart`, `add_to_cart`, `update_cart_item`, `remove_from_cart`, `get_preferences`, `save_memory`, `recall_memories`, `get_orders`, `get_order_status`, `search_policies`, `get_fulfillment_options`.
- **Presentation tools** (custom tools your app executes): `present_products`, `present_comparison`, `present_plan`, `present_guide`, `present_order_status`, `checkout`, `present_suggestions`.

Of the built-in agent tools only `read` is enabled; the platform loads skill bodies with it.
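A toy model of the two layers, to show that they are independent: the manifest decides
whether a call runs, pauses, or is unavailable, and the server applies its own rules to any
call that reaches it. Both functions, the `always_allow` label, the cap of 5, and reading
"provenance" as "the id came from an earlier result" are assumptions for illustration;
`docs/safety.md` has the actual rules.

```python
# Illustrative subset of the manifest; `always_allow` is an assumed label for reads.
MANIFEST_POLICY = {"search_products": "always_allow", "add_to_cart": "always_ask"}
MAX_QUANTITY = 5  # hypothetical cap


def platform_gate(tool: str) -> str:
    """Hypothetical model of the manifest layer."""
    policy = MANIFEST_POLICY.get(tool)
    if policy is None:
        return "unavailable"  # deny-by-default: not enabled in the manifest
    return "pause" if policy == "always_ask" else "run"


def server_accepts_add(product_id: str, quantity: int, returned_ids: set) -> bool:
    """Hypothetical model of the server layer; it never reads MANIFEST_POLICY."""
    # Assumption: provenance means the server returned this id earlier.
    return product_id in returned_ids and 1 <= quantity <= MAX_QUANTITY


print(platform_gate("add_to_cart"), platform_gate("new_server_tool"))  # pause unavailable
print(server_accepts_add("sku-1", 9, {"sku-1"}))  # False: over the cap even if confirmed
```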

## Keeping the manifest in sync

The manifest references `../../skills/`, so skill edits reach the next deploy. `system.md`
is derived from `shopping_agent.prompt` and the custom tools in `agent.yaml` from
`shopping_agent.tools.registry`; `scripts/check.py` compares both, and the tool lists above,
with their sources. The MCP server reads its descriptions from the registry at startup.
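One way to compare a tool list with its source is a set difference in both directions. A
minimal sketch, not the code in `scripts/check.py`: both helpers are hypothetical, and the
inline text and name set stand in for this file and the registry.

```python
import re


def documented_tools(readme: str, label: str) -> set:
    """Hypothetical helper: collect the backticked names in one tool-list bullet."""
    line = next(l for l in readme.splitlines() if l.startswith(f"- **{label}**"))
    # Drop the parenthetical so a name like `storefront` is not counted as a tool.
    _, _, names = line.partition("): ")
    return set(re.findall(r"`([a-z_]+)`", names))


def drift(documented: set, source: set) -> dict:
    """Hypothetical helper: report names missing from either side."""
    return {"undocumented": sorted(source - documented), "stale": sorted(documented - source)}


# Stand-ins for the README text and the names the registry would supply.
readme = "- **Storefront tools** (from the `storefront` MCP server): `search_products`, `add_to_cart`."
registry = {"search_products", "add_to_cart", "get_cart"}
print(drift(documented_tools(readme, "Storefront tools"), registry))
# {'undocumented': ['get_cart'], 'stale': []}
```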

[`docs/safety.md`](../../docs/safety.md) lists what the server enforces; the identity section
of the server's README describes the change a production deployment has to make.
