# storefront-mcp-server

The MCP server that a hosted shopping agent calls. It exposes the storefront tools over a
`StorefrontBackend` and runs them through `shopping_agent.executor`, with one executor, and
therefore one provenance record, per connection. Each tool is listed with the registry's
description and input schema, so the hosted agent sees the same contract as the other two
paths. By default it serves the retail example's mock storefront.

```
hosted agent  ──MCP (streamable HTTP)──►  storefront_mcp_server.py  ──►  StorefrontBackend  ──►  your systems
```
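
A minimal sketch of the one-executor-per-connection rule, showing why products seen on one
connection do not count as provenance on another. `Executor`, `ConnectionExecutors`, and the
set-of-ids provenance record are hypothetical stand-ins, not the `shopping_agent.executor` API.

```python
from dataclasses import dataclass, field


@dataclass
class Executor:
    """Hypothetical stand-in: one executor holds one provenance record."""

    seen_product_ids: set[str] = field(default_factory=set)


class ConnectionExecutors:
    """Hypothetical registry that keeps one executor per connection."""

    def __init__(self) -> None:
        self._by_connection: dict[str, Executor] = {}

    def get(self, connection_id: str) -> Executor:
        # Create the executor on first use, then reuse it for the same connection.
        if connection_id not in self._by_connection:
            self._by_connection[connection_id] = Executor()
        return self._by_connection[connection_id]

    def close(self, connection_id: str) -> None:
        # Dropping the executor also drops its provenance record.
        self._by_connection.pop(connection_id, None)


executors = ConnectionExecutors()
executors.get("conn-a").seen_product_ids.add("sku-1")  # hypothetical ids
```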

| Tool | Kind |
|---|---|
| `search_products` | read; records provenance |
| `get_product_details` | read; records provenance |
| `get_cart` | read |
| `add_to_cart` | write; provenance-gated and capped |
| `update_cart_item` | write; provenance or cart membership; capped |
| `remove_from_cart` | write; provenance or cart membership |
| `get_preferences` | read; profile plus injected memory facts |
| `save_memory` | write; validated and filtered |
| `recall_memories` | read |
| `get_orders` | read; order items count as provenance |
| `get_order_status` | read |
| `search_policies` | read |
| `get_fulfillment_options` | read |

Presentation tools are custom tools in the manifest that the host application executes, so
none are served here. There is no `load_skill` tool, because the platform loads skills itself.

## Run

```bash
python shopping-agent/managed-agents/storefront-mcp-server/storefront_mcp_server.py   # 127.0.0.1:8200/mcp
```

Environment: `STOREFRONT_MCP_HOST`, `STOREFRONT_MCP_PORT`, `STOREFRONT_MCP_USER_ID`,
`STOREFRONT_MCP_SESSION_ID`, `STOREFRONT_MCP_MEMORY_FILE`.

The server refuses any host other than loopback unless you set
`STOREFRONT_MCP_UNSAFE_ALLOW_NO_AUTH=1`, which asserts that your authenticating gateway is in
front of it (see `commerce_common.mcp_server`). During development, reach it through an HTTPS
tunnel that terminates on loopback and rewrites the `Host` header to `127.0.0.1:<port>`;
otherwise the server's DNS-rebinding check answers 421.
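
A rough sketch of those two checks, not the code in `commerce_common.mcp_server`. The function
names are hypothetical.

```python
import ipaddress
from collections.abc import Mapping
from http import HTTPStatus


def is_loopback(host: str) -> bool:
    return ipaddress.ip_address(host).is_loopback  # this sketch takes IP addresses only


def resolve_host(env: Mapping[str, str]) -> str:
    """Hypothetical startup check: refuse non-loopback hosts without the opt-in flag."""
    host = env.get("STOREFRONT_MCP_HOST", "127.0.0.1")
    if not is_loopback(host) and env.get("STOREFRONT_MCP_UNSAFE_ALLOW_NO_AUTH") != "1":
        raise PermissionError(f"refusing non-loopback host {host}")
    return host


def host_header_status(host_header: str, port: int) -> HTTPStatus:
    """Hypothetical per-request check against DNS rebinding."""
    # The tunnel rewrites Host to 127.0.0.1:<port>; the check answers 421 otherwise.
    if host_header == f"127.0.0.1:{port}":
        return HTTPStatus.OK
    return HTTPStatus.MISDIRECTED_REQUEST  # 421
```

A tunnel that forwards its public hostname in `Host` fails the second check even though the
connection itself arrives on loopback, which is why the rewrite is needed.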

## Your backend

```python
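from my_shop import MyMemoryStore, MyStorefrontBackend  # hypothetical module: your implementations
from storefront_mcp_server import build_server

# Replace the default mock storefront with your own backend and memory store.
server = build_server(backend=MyStorefrontBackend(), memory_store=MyMemoryStore())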
server.run(transport="streamable-http")
```

`build_server` also takes a `ShoppingAgentConfig` (caps, memory settings) and a
`memory_write_filter`. What the executor enforces is listed in
[`docs/safety.md`](../../../docs/safety.md).

## Identity

The reference server acts for one customer named by `STOREFRONT_MCP_USER_ID`. A
production server derives the customer from the authenticated request, builds a
`ShoppingSessionContext` per connection from it, and keys the executor, cart, and memory
by that identity; a user id is never a tool argument. Put the server behind HTTPS with a
credential registered in a Managed Agents vault: one vault credential per customer session,
or a service credential plus a signed customer claim your gateway verifies on each request.

Tests: `pytest shopping-agent/managed-agents/storefront-mcp-server/tests` connects over an
in-memory MCP session and exercises the tools in the table above.
